# MongoDB on Claude Managed Agents

Setup boilerplate for the [**Fraud Review Agent with MongoDB Atlas and Claude Managed Agents**](../CMA_with_mongodb_atlas.ipynb)
cookbook. The **teaching code lives inline in the notebook**: the four retrieval pipeline
builders, the custom-tool handlers, and the `requires_action` gate loop are all defined there.
This package holds only the supporting pieces the notebook relies on but does not walk through.

| Module | What's inside |
| --- | --- |
| [`config.py`](config.py) | Tunables, index names, and the MongoDB server-version check (`supports_rank_fusion`). |
| [`embeddings.py`](embeddings.py) | An embedding + rerank client that adapts the MongoDB Atlas AI endpoint to the `voyageai` interface, so the cookbook is provider-agnostic. |
| [`tools.py`](tools.py) | MongoDB Atlas setup: seed the collection, create the vector + Atlas Search indexes, wait until they are queryable and synced, and run preflight checks. Also holds the shared decision/audit document shapers used by the notebook's `record_decision` handler and the AP2 module. |
| [`ap2_mandates.py`](ap2_mandates.py) | AP2 (Agent Payments Protocol) mandate signing and verification (ES256 JWTs). The notebook treats it as a crypto black box: it calls `verify_mandates` and acts on the verdict. |
| [`seed.py`](seed.py) | Loads the plaintext fixture [`seed_transactions.jsonl`](../example_data/mongodb_on_cma/seed_transactions.jsonl) from `../example_data/mongodb_on_cma/`. |
| [`self_hosted_sandbox/`](self_hosted_sandbox/) | The Docker image for the cookbook's Path B: a self-hosted sandbox with `pymongo` inside, where the agent queries MongoDB from `bash` and `MONGO_URI` is an ordinary container env var. Not a Python module, and nothing imports it. |
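
The server-version check in `config.py` gates use of the `$rankFusion` aggregation
stage, which needs MongoDB 8.0+. A minimal sketch of such a check follows, reading `versionArray` from
`pymongo`'s `MongoClient.server_info()`. The helper name and the stub client are illustrative,
not the code of `supports_rank_fusion`.

```python
# $rankFusion needs MongoDB 8.0+.
MIN_VERSION = (8, 0)


def server_version_at_least(client, minimum):
    """Hypothetical helper: True if the server's (major, minor) is >= minimum."""
    # server_info() returns the buildInfo document; versionArray starts with major, minor.
    major, minor = client.server_info()["versionArray"][:2]
    # Compare integer tuples: as strings, "10.0" would sort before "8.0".
    return (major, minor) >= tuple(minimum)


class StubClient:
    """Hypothetical stand-in for MongoClient so the sketch runs without a cluster."""

    def __init__(self, version_array):
        self._version_array = version_array

    def server_info(self):
        return {"versionArray": self._version_array}


print(server_version_at_least(StubClient([7, 0, 12, 0]), MIN_VERSION))  # False
```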
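
Atlas builds search indexes asynchronously, which is why `tools.py` waits after creating them.
One way to sketch the "queryable" half of that wait is to poll `pymongo`'s
`Collection.list_search_indexes()` and check each index's `queryable` flag. The function name,
index names, timings, and stub collection are assumptions for illustration, and the "synced"
check that `tools.py` also performs is left out.

```python
import time


def wait_until_queryable(collection, names, timeout_s=300.0, poll_s=5.0):
    """Hypothetical helper: block until every named search index is queryable.

    Returns the number of polls made. Default timings are assumptions.
    """
    deadline = time.monotonic() + timeout_s
    polls = 0
    while True:
        polls += 1
        ready = {
            index["name"]
            for index in collection.list_search_indexes()
            if index.get("queryable")
        }
        # An index missing from the listing counts as pending too.
        pending = set(names) - ready
        if not pending:
            return polls
        if time.monotonic() >= deadline:
            raise TimeoutError(f"indexes not queryable: {sorted(pending)}")
        time.sleep(poll_s)


class StubCollection:
    """Hypothetical stand-in whose text index becomes queryable on the third poll."""

    def __init__(self):
        self._calls = 0

    def list_search_indexes(self):
        self._calls += 1
        # Index names are made up for this sketch.
        return [
            {"name": "vector_idx", "queryable": True},
            {"name": "text_idx", "queryable": self._calls >= 3},
        ]


print(wait_until_queryable(StubCollection(), ["vector_idx", "text_idx"], poll_s=0))  # 3
```

The deadline turns a stuck index build into a clear error instead of a hung notebook cell.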

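The MongoDB credential (`MONGO_URI`) only ever lives on your side of the boundary. With the
custom-tool handlers, `pymongo` runs host-side in the notebook, never in the agent context or
its sandbox. Path B is the exception: the credential sits in the sandbox's environment, but you
host that container yourself. See the cookbook for the connection pattern and the end-to-end
fraud-review agent.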
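
A minimal sketch of the host-side handler pattern: the host process reads `MONGO_URI`, a handler
closes over the collection, and only a serialized result crosses back to the agent. The database,
collection, and field names are the cookbook's. The function names are hypothetical, as is the
dict-in, string-out handler shape; the notebook's own handlers are the reference.

```python
import json
import os


def connect():
    """Hypothetical host-side setup: the only place MONGO_URI is read."""
    from pymongo import MongoClient  # imported lazily so the stub demo needs no driver

    # Database and collection names as in the cookbook.
    return MongoClient(os.environ["MONGO_URI"])["fraud_review_demo"]["transactions"]


def make_lookup_handler(collection):
    """Hypothetical factory: returns a tool handler bound to a host-side collection."""

    def lookup(tool_input):
        # str() stops agent-supplied input such as {"$ne": None} acting as a query operator.
        txn_id = str(tool_input["transaction_id"])
        doc = collection.find_one({"transaction_id": txn_id}, {"_id": 0})
        # Only this JSON string is returned to the agent, never the client or the URI.
        return json.dumps(doc if doc is not None else {"error": "not found"}, default=str)

    return lookup


class StubTransactions:
    """Hypothetical stand-in for connect(), holding one made-up record."""

    def find_one(self, query, projection=None):
        if query == {"transaction_id": "t1"}:
            return {"transaction_id": "t1", "amount": 42}
        return None


lookup = make_lookup_handler(StubTransactions())
print(lookup({"transaction_id": "t1"}))  # {"transaction_id": "t1", "amount": 42}
```

Against a real cluster, `make_lookup_handler(connect())` would replace the stub.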
