# Self-hosted sandbox for the MongoDB cookbook

This is the image behind **Path B** of the
[MongoDB Atlas cookbook](../../CMA_with_mongodb_atlas.ipynb): a self-hosted
sandbox that bundles `pymongo`, so the agent can query MongoDB from its `bash`
tool. It lives here because that notebook depends on it. The general-purpose
self-hosted sandbox demos, with Docker and five cloud providers, are in
[claude-quickstarts](https://github.com/anthropics/claude-quickstarts/tree/main/managed-agents/self-hosted-sandboxes).

The host runs `ant beta:worker poll` directly. For each claimed work item, its
`--on-work` script (`on-work.sh`) uses `docker run` to start a per-session
container whose entrypoint is `ant beta:worker run`. Each container gets a
`/workspace` (the agent's working tree, where skills are downloaded) backed by
a per-session Docker volume, so the tree and skills survive across containers
within one session.

It is plain Docker on a host you control, with the same CLI and the same env
contract as the
[`docker/` quickstart](https://github.com/anthropics/claude-quickstarts/tree/main/managed-agents/self-hosted-sandboxes/docker).

- **`Dockerfile`**: the per-session image, with a pinned `ant` CLI, `WORKDIR
  /workspace`, and `ENTRYPOINT ["ant","beta:worker","run", …]`. The CLI owns
  the heartbeat, backlog reconciliation, SSE, the `bash`/`read`/`write`/`edit`/
  `glob`/`grep` toolset, and the work-item force-stop on exit.
- **`on-work.sh`**: invoked by the poller once per work item. It reads the
  `ANTHROPIC_{WORK_ID,ENVIRONMENT_ID,SESSION_ID,ENVIRONMENT_KEY}` variables the
  poller sets, drains the work JSON on stdin, and `exec`s a `--rm` per-session
  container in the **foreground** (idempotent: a duplicate item for a live
  session is a no-op). It must block until the container exits, because
  `ant beta:worker poll` posts a stop on the work item the moment the
  `--on-work` script returns (no CLI opt-out). A detached `docker run -d` would
  let the poller stop the work before the container could claim it, so the
  `bash` tool call would never run.
- **`start.sh`**: builds the image and `exec`s the host poller with
  `--on-work on-work.sh`.
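
The `on-work.sh` flow can be sketched roughly as follows. This is not the
script itself: `handle_work` and the `cma-sandbox` image name are hypothetical,
the `cma-<session_id>` container name is inferred from the `docker logs`
example under **Run**, and the `ANTHROPIC_AUTH_TOKEN` / `MONGO_URI` forwarding
is left out for brevity.

```sh
# Hypothetical sketch of an --on-work handler.
handle_work() {
  : "${ANTHROPIC_SESSION_ID:?set by the poller}"
  name="cma-${ANTHROPIC_SESSION_ID}"   # assumed container name pattern

  # Drain the work JSON the poller sends on stdin.
  cat > /dev/null

  # Idempotency: if this session's container is already running, do nothing.
  running=$(docker container inspect -f '{{.State.Running}}' "$name" 2>/dev/null || true)
  if [ "$running" = "true" ]; then
    echo "session ${ANTHROPIC_SESSION_ID} already live; skipping"
    return 0
  fi

  # No -d: this call blocks until the container exits.
  # `-e NAME` with no value copies NAME from the current environment.
  docker run --rm --name "$name" \
    -v "cma-ws-${ANTHROPIC_SESSION_ID}:/workspace" \
    -e ANTHROPIC_WORK_ID -e ANTHROPIC_ENVIRONMENT_ID \
    -e ANTHROPIC_SESSION_ID -e ANTHROPIC_ENVIRONMENT_KEY \
    "${IMAGE:-cma-sandbox}"   # hypothetical image name
}
```

The real script uses `exec` for the final step, which replaces the shell with
the `docker` client; either way, nothing returns to the poller until the
container is done.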

The idle policy is the SDK default: each container exits 60s after a
`session.status_idle` event with `stop_reason: end_turn`; any other event
resets the clock. `--rm` then removes the container, while the per-session
volume persists for the next message in that session.

No org API key is used anywhere: the only Anthropic credential is the
**environment key**. The poller uses it to claim work, and it is passed into
each container twice: as `ANTHROPIC_ENVIRONMENT_KEY` (for the per-session
calls: event stream, lease heartbeat, force-stop) **and** as
`ANTHROPIC_AUTH_TOKEN`. The second name is needed because the CLI's
skill-download client resolves only `ANTHROPIC_API_KEY` /
`ANTHROPIC_AUTH_TOKEN`, not `ANTHROPIC_ENVIRONMENT_KEY`; without it, skills
silently fail to download.
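
One way to pass the same key under both names, as a minimal sketch
(`run_with_env_key` is a hypothetical helper, and it assumes
`ANTHROPIC_ENVIRONMENT_KEY` is already exported):

```sh
# Hypothetical helper: forwards the environment key under both names.
# Remaining arguments (other flags, image) are passed to `docker run`.
run_with_env_key() {
  : "${ANTHROPIC_ENVIRONMENT_KEY:?environment key is required}"
  ANTHROPIC_AUTH_TOKEN="$ANTHROPIC_ENVIRONMENT_KEY" \
    docker run --rm \
      -e ANTHROPIC_ENVIRONMENT_KEY \
      -e ANTHROPIC_AUTH_TOKEN \
      "$@"
}
```

Passing `-e NAME` without a value keeps the key off the `docker` command line,
so it does not appear in the argument list shown by `ps`.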

## Querying MongoDB from the sandbox

This image bundles `python3` + `pymongo`, and `on-work.sh` forwards an optional `MONGO_URI`
into each per-session container, so the agent can query MongoDB straight from its `bash` tool:

```sh
python3 -c 'import os; from pymongo import MongoClient; \
c = MongoClient(os.environ["MONGO_URI"]); \
print(list(c["mydb"]["mycoll"].find({}, {"_id": 0}).limit(5)))'
```

Set `MONGO_URI` on the host before running `./start.sh` (it flows poller → `on-work.sh` → container):

```sh
export MONGO_URI="mongodb+srv://<user>:<password>@<cluster>/"
```
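
To confirm the variable made it through, you could ping MongoDB from inside a live session
container. A sketch, assuming the container is named `cma-<session_id>`; `check_mongo` is a
hypothetical helper:

```sh
# Hypothetical check: pings MongoDB using the container's own MONGO_URI.
check_mongo() {
  # Assumed container name pattern; the container must still be running.
  docker exec "cma-${1:?usage: check_mongo <session_id>}" python3 -c '
import os
from pymongo import MongoClient

# Fail after 5s instead of waiting for the longer default timeout.
client = MongoClient(os.environ["MONGO_URI"], serverSelectionTimeoutMS=5000)
print(client.admin.command("ping"))
'
}
```

A `KeyError` means `MONGO_URI` was not forwarded; a server-selection timeout points to network
access instead.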

`MONGO_URI` is **your** secret, not Anthropic's. Because you build and run this container, the
URI is a normal env var that never reaches the control plane or the session event history, which
is the self-hosted advantage. (A *cloud* sandbox has no env-var or vault channel for a database
secret, so there you keep the credential host-side behind a custom tool instead. See the
[MongoDB-on-CMA landing page](../README.md) and the
[cookbook](../../CMA_with_mongodb_atlas.ipynb), whose Section 1
walks through all three connection paths.)

The agent's `bash` runs inside this container, so it can read `MONGO_URI`. That is fine when you
trust the task. For least privilege, swap the built-in toolset for your own worker tool that
exposes a narrow `mongo_query(...)` instead of the raw URI. Prefer the MongoDB shell? Add
`mongosh` to the image (from MongoDB's apt repo) and call `mongosh "$MONGO_URI" --eval '…'`.
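
The logic behind such a tool might look like this minimal sketch. The signature, the allowlist,
and the 50-document cap are assumptions for illustration, and registering it as a worker tool is
not shown.

```sh
# Hypothetical narrow query: read-only, allowlisted collection, capped size.
mongo_query() {
  coll=$1
  limit=${2:-5}

  # Assumed allowlist; extend it with the collections the agent may read.
  case "$coll" in
    mycoll) ;;
    *) echo "collection not allowed: $coll" >&2; return 1 ;;
  esac

  # Reject non-digits, and reject 0, which MongoDB treats as "no limit".
  case "$limit" in
    *[!0-9]*) echo "limit must be a number" >&2; return 1 ;;
  esac
  if ! { [ "$limit" -ge 1 ] && [ "$limit" -le 50 ]; }; then
    echo "limit must be between 1 and 50" >&2
    return 1
  fi

  # Values are passed as arguments, never spliced into the Python source.
  python3 -c '
import os, sys
from bson.json_util import dumps
from pymongo import MongoClient

coll = MongoClient(os.environ["MONGO_URI"])["mydb"][sys.argv[1]]
print(dumps(list(coll.find({}, {"_id": 0}).limit(int(sys.argv[2])))))
' "$coll" "$limit"
}
```

This narrows access only if the agent has no other tool, such as `bash`, that can read
`MONGO_URI` directly.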

## Prerequisites

- Docker
- `ant` on the host's PATH, the **same build** pinned in `Dockerfile`
  (`ARG ANT_VERSION`). Install it:

  ```sh
  VERSION=1.10.0   # must match ANT_VERSION in Dockerfile
  OS=$(uname -s | tr '[:upper:]' '[:lower:]')
  ARCH=$(uname -m | sed -e 's/x86_64/amd64/' -e 's/aarch64/arm64/')
  curl -fsSL "https://github.com/anthropics/anthropic-cli/releases/download/v${VERSION}/ant_${VERSION}_${OS}_${ARCH}.tar.gz" \
    | sudo tar -xz -C /usr/local/bin ant
  ant --version
  ```
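
To catch a host/image mismatch early, a check along these lines could run
before `./start.sh`. `check_ant_version` is a hypothetical helper; it assumes
the pin is written unquoted as `ARG ANT_VERSION=x.y.z` and that
`ant --version` prints an `x.y.z` number.

```sh
# Hypothetical check: compares the host `ant` with the Dockerfile pin.
check_ant_version() {
  # Assumed pin format: ARG ANT_VERSION=x.y.z
  want=$(sed -n 's/^ARG ANT_VERSION=//p' "${1:-Dockerfile}" | head -n 1)
  # Assumed output: take the first x.y.z number `ant --version` prints.
  have=$(ant --version | grep -oE '[0-9]+\.[0-9]+\.[0-9]+' | head -n 1)
  if [ -n "$want" ] && [ "$want" = "$have" ]; then
    echo "ok: ant $have"
  else
    echo "mismatch: Dockerfile pins '$want', host has '$have'" >&2
    return 1
  fi
}
```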

## Run

```sh
export ANTHROPIC_ENVIRONMENT_ID=env_...
export ANTHROPIC_ENVIRONMENT_KEY=sk-ant-oat...
./start.sh
```

Then create a session pointing at that `ANTHROPIC_ENVIRONMENT_ID` and send it a
message. You should see, in order:

```
[start] polling env=env_... base=https://api.anthropic.com
[on-work] session=sesn_... work=work_... container=... (started)
```

Container logs (`docker logs cma-sesn_...`) show the JSON output of
`ant beta:worker run`: `downloaded skill …`, `executing tool …`, etc. The
container is removed after it idles out; the `cma-ws-<session_id>` volume
remains for that session's next message (discard it with `docker volume rm`).
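
Since these volumes accumulate, a pair of small helpers may be handy for
cleanup. The function names are hypothetical; only the `cma-ws-` prefix comes
from this setup.

```sh
# Hypothetical helper: lists the names of per-session workspace volumes.
list_workspaces() {
  docker volume ls -q --filter name=cma-ws-
}

# Hypothetical helper: deletes one session's working tree and skills.
discard_workspace() {
  docker volume rm "cma-ws-${1:?usage: discard_workspace <session_id>}"
}
```

Docker refuses to remove a volume that a container is using, so a live
session's workspace cannot be deleted this way.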

Unlike the [webhook-started providers](https://github.com/anthropics/claude-quickstarts/tree/main/managed-agents/self-hosted-sandboxes) in claude-quickstarts, this setup has no
webhook: `ant beta:worker poll` long-polls the environment directly, so
nothing needs to be exposed to the internet.
